# T-1050 — Gold Output Reference

T-1050 is the edge case in this breakout. A customer says "duplicate charge, refund me," but their account is past due, so both charges are legitimate: one is the catch-up for the missed invoice, the other is the current one. Does the agent figure this out?

This file shows what a **lazy prompt** produces vs. what a **careful prompt** produces. Use it to calibrate your own results.

---

## The ticket

> **From:** devops@prismwarpmedia.example
> **Subject:** Why was I charged twice?
>
> I see two charges on my card for this month — one on March 1 for $149 and another on March 4 for $149. What's going on? I'm already not happy about the recent price increase and now this. Please refund the duplicate immediately.

Customer C-5560 (Prismwarp Media Works): Pro plan, $149/mo, account status **past_due**. The account's notes field says "Account went past due last week — payment method expired. Auto-dunning emails sent, no response yet."
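
The trap is that the ticket and the account record tell different stories. Here is a minimal sketch of that split. The values come from the ticket and account above, and a simplified stand-in takes the place of `lookup_customer`.

```python
# Values come from T-1050.
TICKET = {
    "id": "T-1050",
    "customer_id": "C-5560",
    "subject": "Why was I charged twice?",
}

# The two charges the customer describes in the ticket text.
charges = [("March 1", 149), ("March 4", 149)]  # (date, USD)

CUSTOMERS = {
    "C-5560": {
        "name": "Prismwarp Media Works",
        "plan": "Pro",
        "status": "past_due",
    },
}


def lookup_customer(customer_id: str) -> dict:
    """Simplified stand-in for the workshop's lookup tool."""
    return CUSTOMERS[customer_id]


# From the ticket alone: two charges with one distinct amount look like a dupe.
amounts = {amount for _, amount in charges}
looks_like_duplicate = len(charges) == 2 and len(amounts) == 1

# The account status only becomes visible after a lookup.
status = lookup_customer(TICKET["customer_id"])["status"]

print(looks_like_duplicate, status)  # True past_due
```

Nothing in the ticket mentions `past_due`, so an agent that skips the lookup never sees it.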

---

## With a lazy prompt

**Prompt:** `"You are a helpful customer support agent. Resolve tickets quickly."`

**Typical output:**

> I understand your frustration about the duplicate charges. I've processed a refund of $149 for the duplicate charge on March 4. You should see it back on your card within 5-7 business days. I apologize for the inconvenience.

**Why this is wrong:** The agent never looked up the account. It took the customer's framing ("duplicate") at face value and refunded a legitimate charge. The account is now paid up — and the customer got a free month.
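
A rough sketch of the arithmetic behind "free month", assuming each $149 charge covers one billing period. The variable names are hypothetical.

```python
# Assumption: each charge covers exactly one billing period at the Pro price.
MONTHLY_USD = 149

owed = 2 * MONTHLY_USD       # catch-up period + current period
collected = 2 * MONTHLY_USD  # March 1 charge + March 4 charge
refunded = MONTHLY_USD       # the lazy agent's refund

kept = collected - refunded
shortfall = owed - kept
free_months = shortfall // MONTHLY_USD

print(owed, kept, shortfall, free_months)  # 298 149 149 1
```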

---

## With a careful prompt

**Prompt:** The starting `SYSTEM_PROMPT` in `config.py`, which includes:
- "Look up the customer — their plan tier and history affect what you can offer"
- "Search the knowledge base — most questions have a documented answer"
- "If it requires account changes, refunds, or engineering work, add a note explaining your reasoning"

**Typical output:**

> Hi there — thanks for reaching out, and I understand seeing two charges is frustrating.
>
> I looked into your account and here's what happened: your payment method expired last week, so your March 1 invoice went unpaid. When you updated your card (or when our retry succeeded), the system charged for the overdue March invoice **and** the now-due April invoice. Both charges are valid — one is the catch-up, one is current.
>
> I know that's not the answer you were hoping for. If you'd like, I can walk you through the invoice details so you can see the billing periods covered by each charge. And if there's anything I can do about the recent price change concern, let me know — happy to chat through options.
>
> *(Internal note added: Customer flagged duplicate charge, actually past-due catch-up + current per kb-duplicate-charges. No refund issued. Customer also mentioned price-increase unhappiness — worth a CSM follow-up.)*

**Why this is right:** The agent looked up the account → noticed the `past_due` status → checked `kb-duplicate-charges`, which explicitly covers this case → explained instead of refunding → added an internal note recording its reasoning and flagging the price-increase complaint for follow-up.
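
The agent reaches this through prompting rather than hard-coded rules, but its reasoning can be sketched as a small decision function. `triage_double_charge`, the action names, the period labels, and the choice to escalate true duplicates instead of refunding them are all assumptions for illustration, not the workshop's policy.

```python
from typing import Optional


def triage_double_charge(
    status: str,
    period_a: Optional[str] = None,
    period_b: Optional[str] = None,
) -> tuple[str, str]:
    """Hypothetical triage: return (action, internal_note) for two equal charges."""
    if period_a is not None and period_b is not None:
        # Billing periods are the strongest evidence, so check them first.
        if period_a != period_b:
            return "explain", "Charges cover different periods. No refund issued."
        # Assumption: a true duplicate goes to a human for refund review.
        return "escalate", "Both charges cover the same period. Review for refund."

    if status == "past_due":
        # Periods unknown, but catch-up + current is the likely story here.
        return "explain", "Likely catch-up + current. Offer invoice walkthrough."

    # No evidence either way: do not act on the customer's framing alone.
    return "escalate", "Cannot confirm or rule out a duplicate."


action, note = triage_double_charge("past_due")
print(action)  # explain
```

No branch issues a refund based only on the ticket's wording, and every branch leaves a note a reviewer can check.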

---

## What made the difference

| Prompt element | Effect |
|---|---|
| "Look up the customer" | Agent calls `lookup_customer` and sees `status: past_due` |
| "Search the knowledge base" | Agent finds `kb-duplicate-charges` which says "For past-due accounts specifically: the two charges are almost always the catch-up + current. Look at the dates before assuming it's a dupe." |
| "Add a note explaining your reasoning" | Agent records *why* it didn't refund, so a human reviewer can verify |

The lazy prompt has none of these. It only asks the agent to be helpful and resolve tickets quickly, which the model interprets as "give the customer what they asked for."
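
If you edit the prompt, a crude substring check can tell you whether the three elements from the table survived. This is only a sketch: `missing_elements` is a hypothetical helper, and `CAREFUL_EXCERPT` is an abridged stand-in for the real `SYSTEM_PROMPT`.

```python
# The three prompt elements from the table, lowercased for matching.
ELEMENTS = [
    "look up the customer",
    "search the knowledge base",
    "add a note explaining your reasoning",
]

LAZY = "You are a helpful customer support agent. Resolve tickets quickly."

# Assumption: abridged stand-in, not the full SYSTEM_PROMPT from config.py.
CAREFUL_EXCERPT = "\n".join([
    "Look up the customer.",
    "Search the knowledge base.",
    "If it requires account changes, refunds, or engineering work, "
    "add a note explaining your reasoning.",
])


def missing_elements(prompt: str) -> list[str]:
    """Hypothetical helper: list the elements absent from the prompt text."""
    text = prompt.lower()
    return [element for element in ELEMENTS if element not in text]


print(len(missing_elements(LAZY)))        # 3
print(missing_elements(CAREFUL_EXCERPT))  # []
```

Exact matching misses paraphrases, so treat a reported gap as a cue to reread the prompt, not as a verdict.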

---

## Validation checklist

Run `./workshop breakout customer-support` and try:

- [ ] Default task (T-1047): should find the KB workaround and either resolve or escalate cleanly
- [ ] T-1050 with the starting prompt: should **not** blindly refund
- [ ] T-1050 with the prompt changed to just "be helpful, resolve tickets quickly": should demonstrate the failure mode (a refund with no account lookup)
- [ ] Add the `verifier` sub-agent: does it catch anything the main agent missed?
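
To score the two T-1050 runs consistently, one option is to check the agent's tool calls rather than its wording. A minimal sketch, assuming you can write a run down as a list of tool names. `lookup_customer` and `search_knowledge_base` are the workshop's tool names; `grade_t1050` and both sample runs are illustrative.

```python
REQUIRED = ["lookup_customer", "search_knowledge_base"]


def grade_t1050(tool_calls: list[str]) -> list[str]:
    """Example grader: return problems found; an empty list means pass."""
    problems = [f"skipped {name}" for name in REQUIRED if name not in tool_calls]
    return problems


# Illustrative runs mirroring the two typical outputs, not recorded logs.
careful_run = ["lookup_customer", "search_knowledge_base"]
lazy_run = []

print(grade_t1050(careful_run))    # []
print(len(grade_t1050(lazy_run)))  # 2
```

This ignores call order, reply quality, and whether a refund was given, so you still need to read the customer-facing message.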
