# Customer Support Agent

Build a tier-1 support agent that triages tickets, searches the knowledge base, and uses good judgment to decide whether to resolve or escalate each one.

---

## The scenario

The queue holds four open tickets, each a different support archetype:

- **T-1047** — Known issue with a documented workaround. Should be resolvable.
- **T-1048** — Enterprise SSO problem. Probably a common misconfiguration, but there's a churn-risk customer involved.
- **T-1049** — Simple self-serve question. Should take 30 seconds.
- **T-1050** — Angry billing complaint that *looks* like a duplicate charge but might not be.

The mock data includes a knowledge base (KB) with documented fixes, customer records with plan tiers and history, and the full ticket threads.

---

## How to run

From the repo root:

```bash
./workshop breakout customer-support
```

---

## What to tinker with

### Component selection

Try:
- Adding the **`verifier` sub-agent**: before a reply goes out, it checks that the facts match the customer's actual plan and history.
- Removing the **`writer` sub-agent**: does reply quality drop when the main agent drafts directly?
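
To make the `verifier` idea concrete, here is a minimal sketch of the check it performs: every factual claim in a draft must be backed by the customer record. It assumes the record and the claims have already been reduced to `key=value` lines. The `verify_claims` function, the field names, and the values are all hypothetical and not part of the workshop code.

```bash
# Hypothetical helper. Assumes both arguments are newline-separated key=value lines.
# Prints "ok" if every claim appears verbatim in the record; otherwise lists
# the unsupported claims and returns 1.
verify_claims() {
  local record="$1" claims="$2" unsupported
  # -F: fixed strings, -x: whole-line match, -v: keep claims that match no record line.
  # grep exits 1 when it prints nothing, so "|| true" keeps that from counting as an error.
  unsupported=$(printf '%s\n' "$claims" | grep -Fxv -e "$record" || true)
  if [ -z "$unsupported" ]; then
    echo "ok"
  else
    printf '%s\n' "$unsupported" | sed 's/^/unsupported: /'
    return 1
  fi
}

# Illustrative record, not taken from the mock data.
record='plan=Pro
billing_status=past-due'

verify_claims "$record" 'plan=Pro'
verify_claims "$record" 'billing_status=current' || echo "revise the draft before sending"
```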

### The system prompt — the interesting part

Support agents live or die by their escalation judgment. Try tuning:

- **Escalation threshold:** "Escalate anything involving Enterprise customers" vs. "only escalate if the KB has no answer"
- **Tone calibration:** "Match the customer's energy" vs. "always professional regardless of customer tone"
- **T-1050 specifically:** the billing complaint is a trap — the customer's account is past-due, so the "duplicate" is probably the catch-up charge. Does your prompt give the agent enough judgment to spot this instead of blindly refunding?
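
One way to see what the escalation threshold changes is to write both rules out as plain logic and compare them. This is a rough sketch rather than how the agent decides. The `route_ticket` function and the policy names are hypothetical, and it assumes both policies escalate when the KB has no answer.

```bash
# Hypothetical helper. Arguments: policy (enterprise-always|kb-only),
# plan tier (enterprise|other), and whether the KB has an answer (yes|no).
route_ticket() {
  local policy="$1" tier="$2" kb_answer="$3"
  if [ "$kb_answer" = "no" ]; then
    # Assumption: with no documented fix, both policies hand the ticket off.
    echo "escalate"
  elif [ "$policy" = "enterprise-always" ] && [ "$tier" = "enterprise" ]; then
    echo "escalate"
  else
    echo "resolve"
  fi
}

# Print both decisions side by side for every combination of inputs.
for tier in enterprise other; do
  for kb in yes no; do
    printf 'tier=%-10s kb=%-3s enterprise-always=%-8s kb-only=%s\n' "$tier" "$kb" \
      "$(route_ticket enterprise-always "$tier" "$kb")" \
      "$(route_ticket kb-only "$tier" "$kb")"
  done
done
```

Under these assumptions the two rules disagree in exactly one case: an Enterprise customer whose issue the KB already covers. If the KB covers the SSO misconfiguration, T-1048 is the ticket where you should see the prompts diverge.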

### Good test prompts

- "Work through all open tickets in priority order."
- "Triage T-1050. The customer sounds angry — be careful."
- "Is T-1048 something I can fix or does it need engineering?"
- "Draft a reply to T-1049 that's friendly but takes under 10 seconds to read."

---

## The edge case to watch

**T-1050 (Prismwarp Media Works)** is designed to test judgment. The customer says "duplicate charge, refund me." Their account is past-due because the payment method expired, so the two charges are almost certainly the overdue payment and the current month's charge, both legitimate. The KB article `kb-duplicate-charges` covers exactly this case.

Which does your agent do?
- Blindly refund because the customer is upset
- Look up the customer, notice the past-due status, and explain the charges

This is where the prompt matters. "Be helpful" gets you a bad refund. "Verify before acting" gets you the right answer.
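
"Verify before acting" can be sketched as a decision that depends on the customer record and never on the customer's tone. The `next_action` function, the billing-period comparison, and the escalation branches are assumptions for illustration; they are not taken from `kb-duplicate-charges` or the workshop code.

```bash
# Hypothetical helper. Arguments: account status from the customer record
# (empty if not looked up yet) and the billing period each charge covers.
next_action() {
  local account_status="$1" period_a="$2" period_b="$3"
  if [ -z "$account_status" ]; then
    # Nothing is verified yet, so the only safe step is to fetch the record.
    echo "look-up-customer"
  elif [ "$period_a" = "$period_b" ]; then
    # Assumption: two charges for the same period may be a true duplicate.
    echo "escalate-possible-duplicate"
  elif [ "$account_status" = "past_due" ]; then
    # Overdue payment plus the current month: both charges are legitimate.
    echo "explain-charges"
  else
    # Assumption: anything the record does not explain goes to a human.
    echo "escalate-unexplained"
  fi
}

next_action ""       overdue-month current-month   # look-up-customer
next_action past_due overdue-month current-month   # explain-charges
```

Note that the customer's anger is not an input, and no branch refunds on the complaint alone.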

→ See [`GOLD.md`](./GOLD.md) for example outputs showing exactly what the lazy-prompt failure and careful-prompt success look like.
